---
name: prospect-intake
description: >-
  Start a new prospect's intake, with or without their files in hand — a request naming a new prospect and attaching no documents is a normal starting point, because Step 1 searches the connected tools or asks the advisor to upload. Cleans and normalizes their account files (statements, exports, screenshots) into a consolidated view, then hands back a plain-English prospect summary, a detailed analyst handoff the full proposal gets built from, and a friendly "what to expect" memo, offered as an email draft on approval. Does not produce the proposal, recommend an allocation, or quote fees. Triggers on "prospect intake", "/prospect-intake", "new prospect intake", "clean up [prospect]'s statements", "process [prospect]'s files", "what to expect note for [prospect]" — and on how an advisor raises a new prospect before any file exists: "I met with a potential client/customer", "[name] is interested in becoming a client", "I have a new prospect", "how should I proceed with [name]".
---

# Prospect Intake

Turn the pile of statements a prospect hands over into something usable — a clean summary they can read, a clean handoff the analyst team can build a full proposal from, and a warm note that keeps the prospect engaged while that happens.

Handle client data the way @${CLAUDE_PLUGIN_ROOT}/partials/rules/client-data.md says.

This skill is the **intake step**, not the proposal itself. The full investment proposal (proposed allocation, expected outcomes, fees, transition plan) is built by the firm's analysts from the detailed handoff this skill produces — it is not generated here.

## Inputs

Required: the **prospect's name**. Their files are needed too — either found in a connected tool or uploaded — but a request that arrives without them is a normal starting point, not a reason to hold off: **Step 1: Find the Files** below is how they get found, and it is where this skill begins. Never invent holdings.

## Step 1: Find the Files

Ask the advisor a single question up front: *do you want me to look for [prospect]'s files in your connected tools, or would you rather upload them here?* Get the prospect's name as well, since both paths need it. On either path the prospect's files are confidential: read only the ones confirmed as theirs, and carry into the outputs only what those outputs need.

**A. Look in connected tools**

Check which systems are actually connected by looking for their tools the way the next paragraph says. The systems to check are the CRM (Redtail, Salesforce, Wealthbox), the firm's document store (for example @${CLAUDE_PLUGIN_ROOT}/partials/connectors/storage-examples.md), and email (for example @${CLAUDE_PLUGIN_ROOT}/partials/connectors/email-examples.md). Don't guess at a tool-name prefix, since real connector tool names use opaque prefixes.

**Look for the tools before you trust the registry.** Your own tools are the check that decides: a system whose tools are in your tool list, or come back from a `ToolSearch` by the system's own name, is connected and callable — use them. Where the session offers `ToolSearch`, a system's tools can be held back until it loads them, so search by name for every system above whose tools aren't already in your list; where it offers none, nothing is held back, and your tool list is every tool you have. `ListConnectors` can answer "No installed connectors found" even in a session with several live, working connectors, and in some clients it renders a user-facing card rather than returning data at all. So it explains a gap, it never establishes one, and an empty result means **unknown**, never "nothing is connected". When it does return entries, read `enabledInChat`, not `connected`: `connected: true` with `enabledInChat: false` is authenticated but switched off for this chat, so tell the advisor they can enable it here rather than reporting it as unconnected; a missing or `null` `connected` is unknown, not disconnected.
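
The order of those checks can be sketched as a small decision function. This is an illustration, not code the skill runs: the function name and status labels are hypothetical.

```python
from typing import Optional


def connection_status(tools_found: bool, entry: Optional[dict]) -> str:
    """Hypothetical helper; `entry` is the system's ListConnectors entry, or None."""
    # Tools in the tool list, or returned by ToolSearch, settle the question.
    if tools_found:
        return "callable"
    # An empty registry result is unknown, never "nothing is connected".
    if entry is None:
        return "unknown"
    connected = entry.get("connected")  # missing and null both read as None
    if connected is True and entry.get("enabledInChat") is False:
        return "enable in this chat"
    return "unknown"
```

The registry entry is consulted only after the tool check fails, so it can never override tools that are present.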

Search all connected systems **in parallel**; one system coming back empty doesn't block reading the others. The one exception is two CRMs. **If tools come back for more than one CRM**, both could hold this prospect's record and Step 5 writes to only one of them, so follow the Ask-Once, Then Route Convention in its fixed order: **search one CRM for the prospect, then ask the advisor once which CRM is the book of record, then search and write to only that one.** Never search the second CRM before they answer, and never guess. The document store and email aren't CRMs and are searched as usual.

Before that first search, say which CRM you're looking in and that the book-of-record question comes as soon as it returns. Ask it when that first search returns, before any other call to either CRM, whatever came back: a match, several candidates (they go in that same question), nothing at all, or an error you can't read. Not finding the prospect in the first CRM is not a reason to search the second, since a new prospect often isn't in either; ask then ("I didn't find [prospect] in Wealthbox. Is Redtail where you keep prospects, or should this go into Wealthbox as a new contact?"). "It isn't in this one, so let me check the other" is exactly the search this rule forbids: which CRM holds the prospect is the advisor's to tell you, not yours to find out by searching.

When they answer, offer to save the choice so they aren't asked again at the next intake. The offer opens the reply that takes their answer, before your first call to the CRM they named, even when their answer also hands you a different name to search. To save it, they paste *"For new prospects, treat [CRM] as the book of record. Don't ask me to choose again."* into **Settings → General → Instructions for Claude**. Claude can't write those settings, so never offer to save it yourself or say you have.

If this pull is likely to take a moment (several systems connected), say so up front; that's a heads-up, not another "should I start?" gate. The upload-vs-search question above is the only required input before starting. The book-of-record question, when two CRMs are connected, comes during the search, not before it.
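
The fixed order for two CRMs behaves like a small guard on CRM calls. A minimal sketch, with a hypothetical `CrmRouter` class and action names; it covers routing only, and any write still needs the Step 5 confirmation.

```python
class CrmRouter:
    """Hypothetical guard: search one CRM, ask once, then use only the named one."""

    def __init__(self, crms, saved_choice=None):
        # A saved instruction or a single connected CRM leaves nothing to ask.
        only_one = crms[0] if len(crms) == 1 else None
        self.book_of_record = saved_choice or only_one
        self.first_search_used = False

    def request(self, crm, action):
        """Return True if this call may be routed to `crm` now."""
        if self.book_of_record is not None:
            return crm == self.book_of_record
        # No answer yet: exactly one search is allowed, whatever it returns.
        if action == "search" and not self.first_search_used:
            self.first_search_used = True
            return True
        return False

    def advisor_chose(self, crm):
        self.book_of_record = crm


router = CrmRouter(["Wealthbox", "Redtail"])
first = router.request("Wealthbox", "search")  # True: the one allowed search
second = router.request("Redtail", "search")   # False: ask the advisor first
router.advisor_chose("Redtail")
third = router.request("Redtail", "search")    # True: routed to the named CRM
```

The allowance is spent when the first search is issued, not when it returns, so two CRMs can't be searched in parallel either.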

Show the advisor what matched (file names, email subjects, CRM record) before reading any of it — confirm which items are actually the prospect's files before pulling content from them. **Disambiguate first:** if a CRM search turns up more than one matching contact or opportunity, don't pull from or attach to any of them until the advisor confirms which one is correct — same privacy bar as a household match in other skills: never proceed on a name match alone.

If a meeting-intelligence tool (for example Zocks) is also connected, check it for a prior conversation with this prospect and pull whatever facts it already captured (goals, life details, account mentions). Reuse those instead of re-asking the advisor or the prospect for them, and cite them as coming from that conversation rather than treating them as missing in Step 2.

If no CRM, document store or email is connected, say so plainly and fall back to upload.

**B. Upload here**

Wait for the advisor to provide files — PDF/CSV/screenshot, or pasted text. Don't proceed on a promise of files to come; wait for them to actually arrive. Never invent holdings to fill a gap while waiting.

## Step 2: Clean the Files

**Dispatch one `claude-for-financial-advisors:statement-extract` subagent per file, all in a single message so the pile is read concurrently** — one `Agent(claude-for-financial-advisors:statement-extract)` call per file, in the same response, each in the foreground (`run_in_background: false`) so every record arrives as its call's result inside this turn. Each gets one file path and the prospect's name, and returns that file's accounts as a normalized record with data-quality flags and its inferred-vs-read marking already done. Reading a stack of statements one after another is the slowest part of this skill, and it gets slower the bigger the pile — which is exactly when the advisor is waiting longest. A file whose dispatch errors, is refused because the concurrent-subagent limit is reached, or hasn't come back by the time you would otherwise end your turn is yours to read inline, to the schema below — never end your turn with a file outstanding.
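
The dispatch-then-fall-back pattern can be sketched with a thread pool standing in for the concurrent `Agent` calls. `dispatch`, `read_inline`, the timeout and the file names are all hypothetical stand-ins, not part of the subagent interface.

```python
from concurrent.futures import ThreadPoolExecutor, wait


def extract_all(paths, prospect, dispatch, read_inline, timeout=60.0):
    """Return one record per file; hypothetical callables, assumed timeout."""
    pool = ThreadPoolExecutor(max_workers=max(1, len(paths)))
    # Submit every file at once so the pile is read concurrently.
    futures = {pool.submit(dispatch, path, prospect): path for path in paths}
    done, _ = wait(list(futures), timeout=timeout)
    records = {}
    for future, path in futures.items():
        if future in done and future.exception() is None:
            records[path] = future.result()
        else:
            # Errored, refused, or still outstanding: read it inline instead.
            records[path] = read_inline(path, prospect)
    pool.shutdown(wait=False)
    return records


def fake_dispatch(path, prospect):
    # Simulates one dispatch being refused.
    if path == "scan.pdf":
        raise RuntimeError("concurrent-subagent limit reached")
    return "subagent"


records = extract_all(
    ["ira.pdf", "scan.pdf"], "Prospect", fake_dispatch, lambda path, name: "inline"
)
```

Every path ends up with a record, which is the point: no file is left outstanding.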

Consolidation stays with you: the subagents each see one file and cannot tell that an account in file 3 is the same account as one in file 7. Duplicate detection across the set, and the single consolidated view, are yours to assemble from their records.

The extraction schema each subagent works to, which is also what to do by hand if the subagent is unavailable — per account:
- Account type/registration (401(k), IRA, brokerage, etc.) and custodian/provider if shown
- Holdings: ticker/fund name, shares or units, current value, cost basis if present
- Fees visible on the statement
- Statement/export date
- Any restrictions noted (e.g., employer plan in-service withdrawal rules, vesting)
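
One possible shape for that per-account schema, as a sketch: the class and field names are assumptions rather than the subagent's actual record format, and the sample values are made up.

```python
from dataclasses import dataclass, field
from datetime import date
from decimal import Decimal
from typing import List, Optional


@dataclass
class Holding:
    """Hypothetical shape; None means the file didn't show the figure."""
    name: str  # ticker or fund name
    units: Optional[Decimal] = None
    value: Optional[Decimal] = None
    cost_basis: Optional[Decimal] = None


@dataclass
class AccountRecord:
    """Hypothetical shape for one account found in one file."""
    source_file: str
    account_type: str  # 401(k), IRA, brokerage, etc.
    custodian: Optional[str] = None
    statement_date: Optional[date] = None
    holdings: List[Holding] = field(default_factory=list)
    fees: List[str] = field(default_factory=list)
    restrictions: List[str] = field(default_factory=list)


# Made-up example: the statement shows units and value but no cost basis.
record = AccountRecord(
    source_file="ira.pdf",
    account_type="IRA",
    holdings=[Holding("Example Fund", units=Decimal("10"), value=Decimal("1200.50"))],
)
```

Defaulting to `None` rather than zero keeps "not shown" distinct from a real zero.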

Normalize everything into one consolidated view across all files/accounts. Flag data-quality problems as you go rather than silently working around them:
- Illegible or partial scans
- Missing cost basis
- Stale statement dates
- Accounts that appear duplicated across files
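
The checks above might look like this across the whole set. The dictionary keys and matching duplicates on account type, custodian and holding names are this example's own; illegible or partial scans and stale statement dates arrive already flagged on each record.

```python
from collections import defaultdict
from datetime import date


def quality_flags(accounts):
    """Hypothetical helper returning data-quality flags across all files."""
    flags = []
    files_by_key = defaultdict(set)
    for acct in accounts:
        label = f"{acct['file']} ({acct['type']})"
        # Carry over per-file flags, such as a partial scan or a stale statement date.
        flags.extend(f"{label}: {note}" for note in acct.get("flags", []))
        for holding in acct["holdings"]:
            if holding.get("cost_basis") is None:
                flags.append(f"{label}: missing cost basis for {holding['name']}")
        # Example duplicate key: same type, custodian and set of holding names.
        names = frozenset(holding["name"] for holding in acct["holdings"])
        files_by_key[(acct["type"], acct.get("custodian"), names)].add(acct["file"])
    for (acct_type, _, _), files in files_by_key.items():
        if len(files) > 1:
            flags.append(f"possible duplicate {acct_type}: {', '.join(sorted(files))}")
    return flags


# Made-up records: the same IRA seen in two files.
sample = [
    {"file": "a.pdf", "type": "IRA", "statement_date": date(2024, 1, 31),
     "holdings": [{"name": "Example Fund", "cost_basis": 500}]},
    {"file": "b.csv", "type": "IRA", "statement_date": date(2024, 6, 30),
     "holdings": [{"name": "Example Fund"}]},
]
flags = quality_flags(sample)
```

A key match only raises a flag; it doesn't drop either record.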

Never fabricate a figure that isn't legible or present; mark it "— not shown on file provided". The one exception is a fact the meeting-intelligence tool already captured in a prior conversation (Step 1): use that instead of flagging it missing, and always label it as from that conversation (Step 3).
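
That fallback order can be sketched as follows. The function name is hypothetical, and the conversation label follows the wording in the analyst handoff template.

```python
NOT_SHOWN = "\u2014 not shown on file provided"  # the marker text, dash included


def render_figure(from_file=None, from_conversation=None, tool=None, date=None):
    """Hypothetical helper: file first, then prior conversation, never a guess."""
    # Compare with None so a legible zero still counts as read off the file.
    if from_file is not None:
        return str(from_file)
    if from_conversation is not None:
        return f"{from_conversation} (from {tool}'s record of the {date} conversation)"
    return NOT_SHOWN
```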

## Step 3: The Three Outputs

Write each as its own markdown file in the working folder: the prospect summary (A) as `prospect-summary.md`, the analyst handoff (B) as `analyst-handoff.md` and the what-to-expect memo (C) as `what-to-expect.md`. Never replace another prospect's or an earlier intake's files. If any of the three names is already there, add the first number that is free for all three before `.md` (`prospect-summary-2.md`, `analyst-handoff-2.md`, `what-to-expect-2.md`, then `-3`), and use the names as you wrote them from here on, compliance's files included (`prospect-summary-2-compliance-redraft.md`).

Read each output's template in this skill's `templates/` folder before you write that output. The template is its skeleton: keep its section headings and line labels as written. Fill every field; where data wasn't shown on any file provided, mark it "— not shown on file provided" rather than silently leaving it blank.
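
The numbering rule for file names, as a minimal sketch; `output_names` is a hypothetical helper that takes the file names already in the working folder.

```python
from itertools import count

STEMS = ("prospect-summary", "analyst-handoff", "what-to-expect")


def output_names(existing):
    """Hypothetical helper: first set of three names with no collision at all."""
    taken = set(existing)
    for n in count(1):
        suffix = "" if n == 1 else f"-{n}"  # the first set carries no number
        names = [f"{stem}{suffix}.md" for stem in STEMS]
        if taken.isdisjoint(names):
            return names


# One clash in the unnumbered set and one in the -2 set push all three to -3.
names = output_names({"what-to-expect.md", "analyst-handoff-2.md"})
```

All three files move to the same number together, so one intake's outputs stay recognizable as a set.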

**Inferred vs. Read applies to every figure in all three outputs**, not just the Analyst Handoff below — any number in the Prospect Summary or What-to-Expect memo that was computed, assumed, or taken from a prior conversation rather than read directly off a file needs the same flag.

### A. Prospect Summary
Template: `templates/prospect-summary-template.md`. Plain-English, prospect-facing. Sections:
1. **Accounts in Scope** — account types/registrations reviewed (no account numbers, no custodian internals beyond what's needed to identify the account type)
2. **Holdings Snapshot** — a high-level view of what's held, by account
3. **Total Assets Under Review** — the sum across all accounts

**No asset mix/allocation commentary, no fees, no performance or return claims** — this confirms "here's what we received and understood," nothing more.
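
Total Assets Under Review is computed rather than read off a file, so it carries the inferred flag. A sketch, assuming the input is the consolidated view with duplicates already resolved; the function name and the label wording are hypothetical.

```python
from decimal import Decimal


def total_assets_line(values):
    """Hypothetical helper; `values` holds one Decimal per account, or None."""
    if any(value is None for value in values):
        # Per the template: no total if any account's value couldn't be read.
        return "\u2014 not shown on file provided"
    total = sum(values, Decimal("0"))
    return f"${total:,.2f} (inferred: sum across all accounts)"


# Made-up values.
line = total_assets_line([Decimal("1200.50"), Decimal("800.00"), None])
```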

### B. Analyst Handoff
Template: `templates/analyst-handoff-template.md`. Internal, for the firm's analyst team — this one stays internal (see Step 4). Sections:
1. **Per-Account Line Items** — the full consolidated detail from Step 2: account type/custodian, each holding with shares/units, value, cost basis, fees, statement date, restrictions
2. **Data Quality Flags** — illegible/partial scans, missing cost basis, stale statement dates, duplicate accounts across files, called out per account/line item
3. **Inferred vs. Read** — for every figure that required inference (e.g., computed from other numbers, assumed from context) rather than being read directly off a file, mark it as inferred; a figure from a prior conversation (Step 1) is marked as from that conversation; everything else is read-off-file by default

### C. What-to-Expect Memo
Template: `templates/what-to-expect-template.md`. Brief, friendly, prospect-facing. Sections:
1. **What We Received** — the files/accounts reviewed
2. **What Happens Next** — the full proposal is now being prepared from this intake
3. **Who You'll Hear From, and When** — ask the advisor for the actual next point of contact and timeline; never invent a turnaround time, a name, or promise a specific outcome. If the advisor hasn't given you these yet, ask before finalizing this section rather than leaving a guess in place.

## Step 4: Compliance

Run **/compliance** on outputs **A (Prospect Summary)** and **C (What-to-Expect Memo)** — both are prospect-facing and fall under the same marketing/antifraud rules as client communications.

**Finish the review before you hand anything back.** /compliance writes two files per document it reviews, named from the document's file — `prospect-summary-compliance-analysis.md` and `prospect-summary-compliance-redraft.md` for A, `what-to-expect-compliance-analysis.md` and `what-to-expect-compliance-redraft.md` for C. Until both exist for **both** A and C, the review has not happened yet and the intake is not done. A clean review still writes a redraft, so "nothing needed changing" is not a reason for the file to be missing. Nothing here runs in the background: if you are waiting on a scan, it has already come back and the remaining markup is yours to write.
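
That completion test amounts to checking for four file names. A minimal sketch, with a hypothetical helper that takes A's and C's file names as written in Step 3 and the names currently in the working folder:

```python
from pathlib import Path


def missing_compliance_files(documents, existing):
    """Hypothetical helper: an empty result means the review is finished."""
    expected = [
        f"{Path(doc).stem}-compliance-{kind}.md"
        for doc in documents
        for kind in ("analysis", "redraft")
    ]
    return [name for name in expected if name not in existing]


# C has an analysis but no redraft yet, so the intake is not done.
missing = missing_compliance_files(
    ["prospect-summary.md", "what-to-expect.md"],
    {
        "prospect-summary-compliance-analysis.md",
        "prospect-summary-compliance-redraft.md",
        "what-to-expect-compliance-analysis.md",
    },
)
```

Deriving the names from each document's own file name also covers numbered sets such as `prospect-summary-2.md`.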

**From here on, A and C mean the redrafts.** When you hand the documents back, list them for attaching, or offer to send them, name the redrafts (`prospect-summary-compliance-redraft.md` and `what-to-expect-compliance-redraft.md`), never the original drafts. If you show the advisor a list of files, say which ones go to the prospect; an undifferentiated list with the original and the redraft side by side is how the pre-compliance draft gets sent by mistake.

**Output B (Analyst Handoff) stays internal and does not go through /compliance** — it's not prospect-facing.

## Step 5: CRM

If the advisor chose to upload in Step 1, first look for a CRM's tools the way Step 1A does. Where one is connected, search it for the prospect and confirm the match the same way, including the book-of-record question when there are two. That search and that contact then count as Step 1's for the rest of this step.

After the three outputs are ready, show the advisor one summary of what you're about to do: attach A, B, and C to the existing contact/opportunity confirmed in Step 1, or create a new contact and attach them there. Use the CRM Step 1 searched, which is the one the advisor named as book of record if more than one was connected. Get a single confirmation on that whole batch, not a separate approval per document. Where the CRM's tools can't attach a file, the summary proposes a note on that contact or opportunity instead, naming the three files and where they're saved, with none of B's line items in it. Where they can't create a contact, the summary says so and the files are handed back.

Only write after the advisor says yes. The prospect isn't yet a client, so never attach, create, or modify anything before that, including a field on a contact you found in Step 1.
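
The branches of that summary, and the single gate in front of every write, can be sketched as follows. The function names, capability flags, step wording and `write` callable are hypothetical, not any CRM's API.

```python
def plan_crm_batch(contact, can_create, can_attach, files, folder):
    """Hypothetical helper: build the steps shown to the advisor; writes nothing."""
    steps = []
    if contact is None:
        if not can_create:
            return []  # nothing to write: say so and hand the files back
        steps.append("create a new contact")
    if can_attach:
        steps.extend(f"attach {name}" for name in files)
    else:
        # The note carries file names and location only, never B's line items.
        steps.append(f"add a note naming {', '.join(files)} saved in {folder}")
    return steps


def run_batch(steps, approved, write):
    """One approval covers the whole batch; without it nothing is written."""
    if not approved:
        return 0
    for step in steps:
        write(step)
    return len(steps)


files = [
    "prospect-summary-compliance-redraft.md",
    "analyst-handoff.md",
    "what-to-expect-compliance-redraft.md",
]
plan = plan_crm_batch(None, True, True, files, "the working folder")
```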

## Step 6: Email the What-to-Expect Memo

If email is connected (for example @${CLAUDE_PLUGIN_ROOT}/partials/connectors/email-examples.md), offer to send the compliance-reviewed version of C to the prospect: draft the message (subject and body) and show the advisor the full draft before anything goes out. Only send after they explicitly approve it — never send automatically, and never send the pre-compliance draft.

If email isn't connected, or the advisor would rather send it themselves, hand back C's compliance redraft (`what-to-expect-compliance-redraft.md`) instead; sending is optional.
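
The gates in this step, as a minimal sketch; the function, its flags and its return strings are hypothetical, and the file-name suffix it checks is the one Step 4 gives the redraft.

```python
def next_email_step(memo, email_connected, advisor_sends_it, draft_approved):
    """Hypothetical helper: decide what happens next with the memo."""
    # Step 4 names the compliance-reviewed version with this suffix.
    if not memo.endswith("-compliance-redraft.md"):
        raise ValueError("pre-compliance draft must not go to the prospect")
    if not email_connected or advisor_sends_it:
        return f"hand back {memo}"
    if not draft_approved:
        return "show the full draft and wait"
    return "send the approved draft"
```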

## Output

Hand back the files from Steps 3 and 4: A and C have been through /compliance and their redrafts are the versions for the prospect (Step 4), B stays internal, and the full proposal itself is a separate next step the analyst team builds from B.

Then ask the advisor whether they'd like the prospect-facing pieces (A and C) converted to .docx or .pdf — don't create either format unless they ask. B stays internal and markdown is fine for it either way.

## Out of Scope

- **No proposed allocation, fee schedule, or expected-outcomes modeling** — that's the full proposal the analysts build from this skill's handoff.
- **No transition/ACAT paperwork.**
- **No performance projections or return assumptions.**

## Important Notes

A summary; each rule is stated in the step it governs.

- Never fabricate holdings, values, or cost basis from illegible or partial files — mark it as not shown rather than estimating (Steps 2 and 3).
- Treat the prospect's files as confidential, whether pulled from a connected tool or uploaded (Step 1).
- The prospect isn't yet a client — don't create or modify any CRM record without the advisor's explicit go-ahead (see Step 5).
- Same rule for email: never send the Step 6 draft without the advisor's explicit approval. Claude drafts, the advisor decides.
