# [Prospect Name] — Analyst Handoff
**Prepared:** [date] · **Advisor:** [name] · **Internal use only — not for prospect distribution**

---

## 1. Per-Account Line Items

### Account: [account type/registration] — [custodian/provider, or "— not shown on file provided"]
**Statement/export date:** [date, or "— not shown on file provided"] · **Restrictions:** [e.g., in-service withdrawal rules, vesting — or "none noted"]

| Holding | Shares/Units | Value ($) | Cost Basis ($) | Fees ($) |
|---|---|---|---|---|
| [ticker/fund name] | [qty, or "— not shown on file provided"] | [$, or "— not shown on file provided"] | [$, or "— not shown on file provided"] | [$, or "— not shown on file provided"] |

*(add one table row per holding; repeat this block, from the account heading through the table, for each account)*

## 2. Data Quality Flags
| Account/Line Item | Flag | Note |
|---|---|---|
| [account or holding] | [illegible/partial scan · missing cost basis · stale statement date · duplicate account] | [detail] |

## 3. Inferred vs. Read
| Figure | Source |
|---|---|
| [account/holding/value] | [one of: read off file (cite the file) · from [tool]'s record of the [date] conversation · inferred (explain how)] |

---
*Internal document for the analyst team building the full proposal. It does not route through /compliance.*
