# [Prospect Name] — What We Reviewed
**Prepared:** [date] · **Advisor:** [name]

---

## 1. Accounts in Scope
| Account Type | Custodian/Provider | Statement Date |
|---|---|---|
| [e.g., Traditional IRA] | [name, or "— not shown on file provided"] | [date, or "— not shown on file provided"] |

## 2. Holdings Snapshot
| Account | Holdings |
|---|---|
| [account label] | [tickers/fund names, or "— not shown on file provided"] |

## 3. Total Assets Under Review
**Total across all accounts:** [$X, or "— not shown on file provided" if any account's value couldn't be read]

---
*This summary confirms what was received and reviewed. It is not an investment proposal, allocation recommendation, fee quote, or performance projection; those come separately once the full proposal is built.*
