# What to Expect — [Prospect Name]
**Prepared:** [date] · **Advisor:** [name]

---

## 1. What We Received
[List the files and accounts reviewed, in plain English, e.g., "your 401(k) statement and brokerage account export."]

## 2. What Happens Next
We are now preparing your full proposal from the information you provided.

## 3. Who You'll Hear From, and When
**Point of contact:** [name; ask the advisor, don't invent one] · **Timeline:** [advisor-provided timeframe; ask the advisor, don't invent one]
